<!-- Copyright 2026 Anthropic PBC -->
<!-- SPDX-License-Identifier: Apache-2.0 -->

# Notes for coding agents

This directory is a workshop. The person you are working with is here to learn Claude Managed Agents. You write all the code; they send one prompt per part and then talk to the agent you built. Work one part at a time.

## What they will say

People type these in their own words. Match the intent, not the wording:

| They say something like | You do |
|---|---|
| "get the agent online", "start", "part 1" | Part 1 |
| "give it a team of investigators", "add multiagent", "part 2" | Part 2 |
| "give it memory", "make it remember", "part 3" | Part 3 |
| "let it write a postmortem PDF", "add the report", "part 4" | Part 4 |
| "next" | The lowest-numbered part that is still a stub |

**One part per request, then stop.** Do not start the next part, even if you can see its stubs and it looks easy. Leave the later stubs raising `NotImplementedError`: the dashboard uses them to show which parts are on. The only exception is an explicit request for all of it, such as "build everything".

Do the parts in order. If an earlier part is still a stub, do that one first and say so. They will not ask you to run the check: always run `python check.py --part N` yourself, and keep fixing and rerunning until it passes. Then stop, say what to try in the dashboard, and tell them what to type for the next part.
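
To work out which part "next" means without calling anything, you can read the source instead of running it. This is a minimal scratch sketch (not a file to add to the repo), assuming each stub raises `NotImplementedError` directly in its body. The `PARTS` grouping, `part2_stub`, `part3_stub` and both helper names are hypothetical; take the real grouping from `agent.py`.

```python
import ast
from typing import Optional

# Hypothetical grouping for illustration; the real one is in agent.py.
PARTS = {
    1: ["setup_agent", "start_session"],
    2: ["part2_stub"],
    3: ["part3_stub"],
}


def stub_names(source: str) -> set:
    """Top-level functions whose body directly raises NotImplementedError."""
    stubs = set()
    for node in ast.parse(source).body:
        if not isinstance(node, ast.FunctionDef):
            continue
        for stmt in node.body:
            if not isinstance(stmt, ast.Raise):
                continue
            # Accept both `raise X` and `raise X("message")`.
            exc = stmt.exc.func if isinstance(stmt.exc, ast.Call) else stmt.exc
            if isinstance(exc, ast.Name) and exc.id == "NotImplementedError":
                stubs.add(node.name)
    return stubs


def next_part(source: str, parts: dict = PARTS) -> Optional[int]:
    """Lowest-numbered part that still has a stub, or None if all are done."""
    stubs = stub_names(source)
    pending = (n for n, names in parts.items() if stubs.intersection(names))
    return min(pending, default=None)
```

Parsing avoids side effects: calling an already finished function just to see whether it raises could create cloud resources.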

## The job

`agent.py` has stub functions that `raise NotImplementedError`, grouped into four parts. When asked to do a part:

1. Read the stub comments for that part. They give the exact call shapes and the values you cannot look up (model constants, mount paths, the beta header). Use them as written.
2. Implement only that part's functions, plus the small additions the comments name in earlier functions (the roster in `setup_agent()`, the memory resources in `start_session()`, the second skill).
3. Run `python check.py --part N`. It drives the live API and prints PASS or FAIL per part. Fix what fails and run it again.
4. Explain what you did in three short bullets: what changed, the Managed Agents concept it uses, and where to see it in the dashboard.
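
Step 3 can be sketched as a small scratch wrapper that runs the check and reads its verdict. The helper names are hypothetical, and it assumes the words PASS and FAIL appear in the output only as verdicts.

```python
import subprocess
import sys


def check_command(part: int) -> list:
    """The command from step 3, using the current interpreter."""
    return [sys.executable, "check.py", "--part", str(part)]


def passed(returncode: int, output: str) -> bool:
    # Assumption: PASS and FAIL appear only as verdicts. A non-zero exit
    # code (for example from an uncaught exception) also counts as failure.
    return returncode == 0 and "PASS" in output and "FAIL" not in output


def run_check(part: int) -> tuple:
    """Run the check once; return (ok, output) so failures can be read."""
    result = subprocess.run(check_command(part), capture_output=True, text=True)
    output = result.stdout + result.stderr
    return passed(result.returncode, output), output
```

It runs the check once on purpose. Each run drives the live API, so change something in `agent.py` before running it again.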

## Rules

- Edit `agent.py` only, plus the files under Optional changes when asked. Do not change `provided.py`, `state.py`, `check.py` or `cleanup.py`.
- Do not open `solutions/`. It is the answer key. Work from the stub comments and the installed `anthropic` package.
- Create cloud resources only through `state.sync(...)`, with `state.name(...)` in every `name=` and `state.owner()` in every `metadata=`. A whole room may share one API key, and this is what keeps people's resources apart.
- Never print, log or paste the API key. Never put it in a prompt, an event or a resource.
- Do not delete or archive anything through the API yourself. `python cleanup.py` does that safely.
- Use the platform's exact names when you explain things: agents, environments, sessions, events, skills, custom tools, multiagent, threads, memory stores, session outputs.

## Optional changes

The person does not edit files by hand. After a part passes, they may ask you to change one of the things in this table. Make the change for them, in the file named:

| Part | What it controls | File |
|---|---|---|
| 1 | What the commander is told | `prompts/commander.md` |
| 2 | How an investigator is briefed and what it hands back | `prompts/investigator.md` |
| 3 | What the team already knows | `memory-seed/*.md` |
| 4 | What the postmortem must contain and how it should look | `skills/postmortem-report/SKILL.md` |

Changes take effect on the next dashboard rerun or `check.py` run: a changed prompt becomes a new agent version, a changed skill folder becomes a new skill version, and a changed `memory-seed/` becomes a freshly seeded store. Sessions already running keep what they started with, so start a new session to see a change.

## Useful facts

- Run the dashboard with `streamlit run app.py`. The chat panel shows which parts are on.
- The log is mounted in the container at `/mnt/session/uploads/app.log`.
- Custom tools run on this machine in `handle_tool()`. A sub-agent's custom tool call arrives on the session stream with `session_thread_id` set; answer it like any other.
- Memory stores attach when a session is created, not afterwards.
- Files the agent writes under `/mnt/session/outputs/` appear in `files.list(scope_id=session_id)` a few seconds after the turn ends.
- Tested with `anthropic==0.116.0`. If a call shape in a stub comment disagrees with a newer SDK, say so instead of guessing.
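
Because session outputs appear a few seconds late, a single `files.list(...)` call right after the turn can miss them. A minimal polling sketch, with `client.beta.files.list` passed in as a callable; each item has a `filename` attribute, and filtering by `scope_id` requires the `managed-agents-2026-04-01` beta header. `wait_for_outputs`, the `.pdf` filter and the retry numbers are hypothetical.

```python
import time


def wait_for_outputs(list_files, session_id, suffix=".pdf", attempts=10, delay=1.0):
    """Poll until a matching output file is listed; return [] if none appears."""
    for attempt in range(attempts):
        # list_files is client.beta.files.list; filtering by scope_id
        # requires the managed-agents-2026-04-01 beta header.
        found = [
            f
            for f in list_files(
                scope_id=session_id, betas=["managed-agents-2026-04-01"]
            )
            if f.filename.endswith(suffix)
        ]
        if found:
            return found
        if attempt < attempts - 1:
            time.sleep(delay)  # no sleep after the final attempt
    return []
```

The attempt limit keeps the caller from waiting forever when the agent wrote no matching file.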
