<!-- Copyright 2026 Anthropic PBC -->
<!-- SPDX-License-Identifier: Apache-2.0 -->

# Notes for Claude Code

This directory is a workshop. The person you are working with is here to learn Claude Managed Agents. You write everything; they paste one prompt per part and then talk to the agent you built. Work one part at a time.

## What they will say

People type these in their own words. Match the intent, not the wording:

| They say something like | You do |
|---|---|
| "get the agent online", "start", "part 1" | Part 1 |
| "give it a team of investigators", "add multiagent", "part 2" | Part 2 |
| "give it memory", "make it remember", "part 3" | Part 3 |
| "let it write a postmortem PDF", "add the report", "part 4" | Part 4 |
| "next" | The lowest-numbered part that is still a stub |

**One part per request, then stop.** Do not start the next part, even if you can see its stubs and it looks easy. Leave the later stubs raising `NotImplementedError`: the dashboard uses them to show which parts are on. The only exception to the one-part rule is an explicit request for all of it, such as "build everything".

Do the parts in order. If an earlier part is still a stub, do that one first and say so. They will not ask you to run the check: always run `python check.py --part N` yourself, and fix and rerun until it passes. Then stop, say what to try in the dashboard, and tell them what to type for the next part.
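
The rule for "next" can be sketched in code: a part is still a stub while any of its functions raises `NotImplementedError`, and you pick the lowest such part. This is a minimal sketch to pin down the rule, not how the dashboard detects stubs and not a file to add. The helper names, the `parts` mapping and the `part_one`/`part_two` functions are hypothetical; the real grouping is in `agent.py`.

```python
import ast
from typing import Dict, List, Optional


def is_stub(func) -> bool:
    """True if the function body has a top-level `raise NotImplementedError`."""
    for stmt in func.body:
        if isinstance(stmt, ast.Raise):
            # Accept both `raise NotImplementedError` and `raise NotImplementedError("...")`.
            exc = stmt.exc.func if isinstance(stmt.exc, ast.Call) else stmt.exc
            if isinstance(exc, ast.Name) and exc.id == "NotImplementedError":
                return True
    return False


def next_part(source: str, parts: Dict[int, List[str]]) -> Optional[int]:
    """Return the lowest-numbered part that still has a stub, or None if all are done."""
    stubs = {
        node.name
        for node in ast.parse(source).body
        if isinstance(node, (ast.FunctionDef, ast.AsyncFunctionDef)) and is_stub(node)
    }
    for number in sorted(parts):
        if stubs.intersection(parts[number]):
            return number
    return None


# Hypothetical source and grouping, for illustration only.
SOURCE = '''
def part_one():
    return "done"

def part_two():
    raise NotImplementedError("part 2")
'''
PARTS = {1: ["part_one"], 2: ["part_two"]}

print(next_part(SOURCE, PARTS))  # prints 2
```

Parsing the source instead of importing it means nothing in `agent.py` runs, so no API call is made.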

## The job

`agent.py` has stub functions that `raise NotImplementedError`, grouped into four parts. When asked to do a part:

1. Read the stub comments for that part. They give the exact call shapes and the values you cannot look up (model constants, mount paths, the beta header). Use them as written.
2. Implement only that part's functions, plus the small additions the comments name in earlier functions (the roster in `setup_agent()`, the memory resources in `start_session()`, the second skill).
3. Run `python check.py --part N`. It drives the live API and prints PASS or FAIL per part. Fix what fails and run it again.
4. Explain what you did in three short bullets: what changed, the Managed Agents concept it uses, and where to see it in the dashboard.
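
Step 3 can be sketched as one run of the check plus a pass test on its output. This is a minimal sketch, assuming `check.py` prints the literal words PASS and FAIL; its exact line format and exit code are not assumed. `passed` and `run_check` are hypothetical names, not functions in this directory.

```python
import re
import subprocess
import sys


def passed(output: str) -> bool:
    """True if the output has at least one PASS and no FAIL."""
    # Assumption: the verdicts appear as standalone uppercase words.
    words = set(re.findall(r"\b(?:PASS|FAIL)\b", output))
    return words == {"PASS"}


def run_check(part: int) -> bool:
    """Run the check once for one part, show its output, and return the verdict."""
    result = subprocess.run(
        [sys.executable, "check.py", "--part", str(part)],
        capture_output=True,
        text=True,
    )
    output = result.stdout + result.stderr
    print(output)  # Read this before editing: it says what failed.
    return passed(output)
```

Output with no verdict at all, such as a traceback, counts as a failure. Each run drives the live API, so change something before you run it again.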

## Rules

- Edit `agent.py` only, plus the files listed under Optional changes when asked. `provided.py`, `state.py`, `check.py` and `cleanup.py` are fixed.
- Do not open `solutions/`. It is the answer key. Work from the stub comments and the installed `anthropic` package.
- Create cloud resources only through `state.sync(...)`, with `state.name(...)` in every `name=` and `state.owner()` in every `metadata=`. A whole room may share one API key, and these names and owner tags are what keep people's resources apart.
- Never print, log or paste the API key. Never put it in a prompt, an event or a resource.
- Do not delete or archive anything through the API yourself. `python cleanup.py` does that safely.
- Use the platform's exact names when you explain things: agents, environments, sessions, events, skills, custom tools, multiagent, threads, memory stores, session outputs.
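
The naming rule is easier to see in miniature: two people create the same resource under one API key, and the owner tag lets each find only their own. This is a minimal sketch with no API calls. `toy_name`, `toy_owner`, the `"owner"` key, the prefix format and the two owner IDs are hypothetical stand-ins; read `state.py` for what `state.name(...)` and `state.owner()` really take and return.

```python
from typing import Dict, List


def toy_name(owner: str, base: str) -> str:
    """Hypothetical stand-in for state.name(...): make the name unique per person."""
    return f"{owner}-{base}"


def toy_owner(owner: str) -> Dict[str, str]:
    """Hypothetical stand-in for state.owner(): tag the resource with its creator."""
    return {"owner": owner}


def owned_by(resources: List[dict], owner: str) -> List[str]:
    """Names of the resources tagged with this owner. Untagged ones never match."""
    return [
        r["name"]
        for r in resources
        if r.get("metadata", {}).get("owner") == owner
    ]


# One list stands in for everything visible to the shared API key.
shared = [
    {"name": toy_name(who, "commander"), "metadata": toy_owner(who)}
    for who in ("user-a", "user-b")  # hypothetical owner IDs
]
shared.append({"name": "commander"})  # created without name or owner tagging

print(owned_by(shared, "user-a"))  # prints ['user-a-commander']
```

In this sketch the untagged resource matches nobody, so no owner-based lookup can claim it.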

## Optional changes

The person does not edit files by hand. After a part passes, they may ask you to change one of the things in this table. Make the change for them, in the file named:

| Part | What it controls | File |
|---|---|---|
| 1 | What the commander is told | `prompts/commander.md` |
| 2 | How an investigator is briefed and what it hands back | `prompts/investigator.md` |
| 3 | What the team already knows | `memory-seed/*.md` |
| 4 | What the postmortem must contain and how it should look | `skills/postmortem-report/SKILL.md` |

Changes take effect on the next dashboard rerun or `check.py` run: a changed prompt becomes a new agent version, a changed skill folder becomes a new skill version, and a changed `memory-seed/` becomes a freshly seeded store. Sessions already running keep what they started with, so start a new session to see a change.

## Useful facts

- Run the dashboard with `streamlit run app.py`. The chat panel shows which parts are on.
- The log is mounted in the container at `/mnt/session/uploads/app.log`.
- Custom tools run on this machine in `handle_tool()`. A sub-agent's custom tool call arrives on the session stream with `session_thread_id` set; answer it like any other.
- Memory stores attach when a session is created, not afterwards.
- Files the agent writes under `/mnt/session/outputs/` appear in `files.list(scope_id=session_id)` a few seconds after the turn ends.
- Tested with `anthropic==0.116.0`. If a call shape in a stub comment disagrees with a newer SDK, say so instead of guessing.
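
Because session outputs show up a few seconds after the turn ends, a single listing can come back empty. A minimal sketch of polling with a deadline, assuming you wrap the listing call in a function with no arguments. `wait_for_outputs`, its parameters, the default timings and both faked listings are hypothetical; take the real call shape for `files.list(scope_id=session_id)` from the stub comments.

```python
import time
from typing import Callable, Iterable, List


def wait_for_outputs(
    list_files: Callable[[], Iterable],
    wanted: Callable[[object], bool] = lambda f: True,
    timeout: float = 30.0,  # assumed default, in seconds
    interval: float = 1.0,  # assumed default, in seconds
) -> List:
    """Poll until a wanted file is listed. Return [] if the deadline passes first."""
    deadline = time.monotonic() + timeout
    while True:
        found = [f for f in list_files() if wanted(f)]
        if found:
            return found
        if time.monotonic() >= deadline:
            return []
        time.sleep(interval)


# Faked listings with hypothetical file names: the PDF appears on the third call.
responses = iter([[], ["draft.txt"], ["draft.txt", "postmortem.pdf"]])
pdfs = wait_for_outputs(
    lambda: next(responses),
    wanted=lambda name: name.endswith(".pdf"),
    interval=0.01,
)
print(pdfs)  # prints ['postmortem.pdf']
```

The `wanted` filter keeps an unrelated file from ending the wait early.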
