<!-- Copyright 2026 Anthropic PBC -->
<!-- SPDX-License-Identifier: Apache-2.0 -->

# Ship Your First Managed Agent

> **Workshop sample.** Not maintained and not accepting contributions.

> **It's 2am. Three pages fire inside half an hour.**
> Inventory is slow. Checkout is slower. Cart is throwing errors.
> Three services, one on-call, and no idea yet whether this is one problem or three.
>
> This workshop builds the agent team that works it out and hands you the postmortem.

A working on-call dashboard for a fictional e-commerce stack. Metrics, Logs and Deploys run out of the box from mock data. There is an **SRE Agent** panel on every page, and it is offline. Bringing it online is the workshop.

You do it in four parts on [Claude Managed Agents](https://platform.claude.com/docs/en/managed-agents/overview). Claude Code writes all of it. You paste one prompt per part, then talk to the agent you just built. There is no code to type by hand.

Expect each question to the agent, and each run of `check.py` (the per-part check), to take one to three minutes. Both run the real agent against the live API.

| Part | You add | What you see |
|---|---|---|
| 1 | One agent with a runbook skill and custom tools | It finds the root cause of one page |
| 2 | Multiagent: an incident commander and an investigator per page | Three threads working in parallel |
| 3 | Memory stores: team history and the agent's own notebook | It recognises patterns and follows team conventions |
| 4 | File output: a postmortem PDF | A download button in the dashboard |

## Setup

You need Python **3.10+**, [Claude Code](https://claude.com/claude-code) and an Anthropic API key. In a workshop, the organiser gives you the key.

```bash
git clone https://github.com/anthropics/cwc-workshops
cd cwc-workshops/ship-your-first-managed-agent

python -m venv .venv
source .venv/bin/activate          # Windows: .venv\Scripts\activate

pip install -r requirements.txt
cp .env.example .env               # then put the ANTHROPIC_API_KEY in .env

python data/generate_log.py        # writes data/app.log (74k lines, not in git)
streamlit run app.py
```

The dashboard opens at `localhost:8501`. Click around: Metrics, Logs and Deploys all work. The SRE Agent panel says *"agent offline"*.

Now open Claude Code in this directory, in a second terminal.

## Part 1: one agent (10 min)

Type into Claude Code, in your own words if you like:

```
get the agent online
```

Claude fills in eight functions in `agent.py`, one each for the **environment**, the log upload, the **skill**, the **agent**, the **session**, the **event** stream loop, the **custom tool** handlers and session deletion.

When `check.py` passes, reload the dashboard, click **+** for a new session and ask:

> What caused the checkout latency spike?

Watch the tool calls. `sandbox` calls run in the agent's cloud container. `local` calls run on your laptop, in `handle_tool()`.
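
A `local` call is roughly a lookup from tool name to Python function. Here is a minimal sketch of that idea, with its own dispatcher, `run_local_tool()`, and sample data. The reference implementation is in `solutions/agent.py`, the tool schemas are in `provided.py` and the fixtures are in `data/`.

```python
import json

# Sample data standing in for deploys.json and metrics.json.
DEPLOYS = [{"service": "checkout", "sha": "0000000"}]
METRICS = {"checkout": {"p99_ms": 250}}


def get_recent_deploys(service: str) -> list[dict]:
    """Sample handler: deploys for one service."""
    return [d for d in DEPLOYS if d["service"] == service]


def get_metrics(service: str) -> dict:
    """Sample handler: metrics for one service, empty if unknown."""
    return METRICS.get(service, {})


TOOLS = {"get_recent_deploys": get_recent_deploys, "get_metrics": get_metrics}


def run_local_tool(name: str, args: dict) -> str:
    """Run one custom tool locally and return JSON text."""
    tool = TOOLS.get(name)
    if tool is None:
        # Report the problem as a result instead of crashing the event loop.
        return json.dumps({"error": f"unknown tool: {name}"})
    return json.dumps(tool(**args))


print(run_local_tool("get_metrics", {"service": "checkout"}))  # {"p99_ms": 250}
```

Returning an error as data lets the agent read it and try something else.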

**Optional, also a prompt for Claude Code:**

```
make the commander end every answer with a one-line status for an exec
```

Then start a new session and ask again. The agent ID stays the same; you just published version 2 of that agent.

## Part 2: multiagent (15 min)

One agent can work one page. Three pages at once need a team.

```
give it a team of investigators
```

Claude adds a second agent, the investigator, and puts it on the roster of your Part 1 agent, which now acts as incident commander. Start a new session and say:

> Three pages are open. Run the incident.

The commander opens one **thread** per page. Each thread is an investigator with its own context and its own model setting, and all threads share one container. The investigators' custom tool calls arrive on the same stream as the commander's. When they report back, the commander compares root causes.
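
Because every call arrives on one stream, a single loop on your laptop can serve the whole team. The sketch below shows that shape with plain dicts. The IDs and thread names are sample data, and `serve_stream` and the reply dicts it returns are the sketch's own.

```python
from collections.abc import Callable, Iterable

# Sample events: calls from different threads arrive interleaved.
EVENTS = [
    {"type": "agent.custom_tool_use", "id": "1", "session_thread_id": "page-a", "name": "get_metrics"},
    {"type": "agent.message", "id": "2"},
    {"type": "agent.custom_tool_use", "id": "3", "session_thread_id": "page-b", "name": "get_recent_deploys"},
    {"type": "agent.custom_tool_use", "id": "4", "session_thread_id": "page-a", "name": "get_recent_deploys"},
]


def serve_stream(events: Iterable[dict], run_tool: Callable[[str], str]) -> list[dict]:
    """Answer every tool call, whichever thread made it."""
    replies = []
    for event in events:
        if event["type"] != "agent.custom_tool_use":
            continue  # non-tool events need no reply here
        # Keep the call ID so each result can be matched to its request.
        replies.append({
            "call_id": event["id"],
            "thread": event["session_thread_id"],
            "result": run_tool(event["name"]),
        })
    return replies


for reply in serve_stream(EVENTS, lambda name: f"ran {name}"):
    print(reply)
```

The loop does not care which thread asked, so one set of handlers can cover the commander and every investigator.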

Before moving on, start one more session and give it the same three pages. It starts from zero and does all the work again. Sessions share nothing with each other yet. Part 3 fixes that.

**Optional, also a prompt for Claude Code:**

```
have each investigator rate its confidence from 1 to 5
```

Then start a new session and ask again.

## Part 3: memory stores (12 min)

Every session so far has started from nothing. The team knows things the agent does not: which services share a database, which log lines are noise, what happened last time.

```
give it memory
```

Claude creates two **memory stores** and mounts both into the session:

- **team history**, read-only, seeded from `memory-seed/`
- **the agent's notebook**, read-write, empty to start

Start a new session (memory attaches when a session is created) and run the incident again. Then open the **Memory** page: the notebook now has notes the agent wrote, with a version history showing which session wrote them.
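
One way to picture this: a store outlives any session, and each session sees it through a mount that is either read-only or read-write. This is a toy in-memory model of that behaviour, not the memory store API. The classes, file names and session IDs are hypothetical.

```python
from dataclasses import dataclass, field


@dataclass
class Store:
    """Hypothetical model of a persistent folder plus its version history."""
    files: dict[str, str] = field(default_factory=dict)
    history: list[tuple[str, str]] = field(default_factory=list)  # (session, path)


@dataclass
class Mount:
    """Hypothetical model of one session's view of a store."""
    store: Store
    session_id: str
    read_only: bool

    def read(self, path: str) -> str | None:
        return self.store.files.get(path)

    def write(self, path: str, text: str) -> None:
        if self.read_only:
            raise PermissionError(f"read-only mount: {path}")
        self.store.files[path] = text
        # Record which session wrote this version.
        self.store.history.append((self.session_id, path))


team_history = Store(files={"conventions.md": "seeded content"})
notebook = Store()  # empty to start

# The first session writes a note; a later session reads it back.
Mount(notebook, "session-1", read_only=False).write("notes.md", "what I found")
print(Mount(notebook, "session-2", read_only=False).read("notes.md"))  # what I found
```

Mounting team history read-only means a wrong guess can only land in the notebook, where the history shows which session made it.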

Now start one more session and give it the same three pages. This time the commander starts from its own notes. Sometimes it answers straight from them in under a minute; sometimes it sends the investigators back out to re-check what the notes say.

**Optional, also a prompt for Claude Code:**

```
teach the team memory a new convention: every postmortem ends with a line on customer impact
```

Then start a new session and ask again. The agent follows the new convention.

## Part 4: file output (10 min)

```
let it write a postmortem PDF
```

Claude attaches a second skill, `postmortem-report`, and implements the download. The skill only says what a postmortem must contain. The agent writes and runs its own code in the sandbox to build the PDF, with charts it computes from the log. Ask:

> Write the postmortem PDF.

Anything the agent writes under `/mnt/session/outputs/` comes back through the Files API. A download button appears under the chat.

**Optional, also a prompt for Claude Code:**

```
make the postmortem open with a one-page exec summary
```

Then start a new session and ask again. Nobody touches layout code: the agent rewrites its own. Editing the skill's folder under `skills/` publishes a new version of the skill.

## The incidents (spoilers)

<details>
<summary>What actually happened</summary>

| Page | Fired | Root cause |
|---|---|---|
| INC-2276 inventory p99 latency | 14:16:05 | Deploy `c81d4e7` at 14:12:40 removed the cache on a heavy SKU lookup |
| INC-2277 checkout p99 latency | 14:36:07 | Deploy `a3f9c21` at 14:31:18 turned one batched query into an N+1 |
| INC-2278 cart error rate | 14:43:30 | No cart change. Checkout's N+1 saturated `db-primary`, which cart shares |
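
An N+1 is one query to fetch a list, then one more query per row. This small SQLite sketch counts statements for both shapes. The tables, columns and function names are hypothetical; the actual change is in `diffs/`.

```python
import sqlite3

# Hypothetical schema and data, for illustration only.
conn = sqlite3.connect(":memory:")
conn.executescript("""
    CREATE TABLE order_items (sku TEXT);
    CREATE TABLE prices (sku TEXT PRIMARY KEY, cents INTEGER);
    INSERT INTO order_items VALUES ('a'), ('b'), ('c');
    INSERT INTO prices VALUES ('a', 100), ('b', 250), ('c', 400);
""")


def load_skus() -> list[str]:
    return [row[0] for row in conn.execute("SELECT sku FROM order_items")]


def prices_batched() -> dict[str, int]:
    """One query for the items, one for all of their prices."""
    skus = load_skus()
    marks = ", ".join("?" for _ in skus)
    sql = f"SELECT sku, cents FROM prices WHERE sku IN ({marks})"
    return dict(conn.execute(sql, skus).fetchall())


def prices_n_plus_one() -> dict[str, int]:
    """One query for the items, then one more per item."""
    sql = "SELECT cents FROM prices WHERE sku = ?"
    return {sku: conn.execute(sql, (sku,)).fetchone()[0] for sku in load_skus()}


def count_queries(fn) -> int:
    """Run fn and count the SQL statements it executes."""
    seen = []
    conn.set_trace_callback(seen.append)
    fn()
    conn.set_trace_callback(None)
    return len(seen)


print(count_queries(prices_batched), count_queries(prices_n_plus_one))  # 2 4
```

Both return the same prices, but only the second sends more queries as the order grows. That extra load is how a checkout change can hurt another service on the same database.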

Three pages, two root causes. The evidence is spread across:

- `app.log`: 74,000 lines of JSON logs the agents grep in their sandbox
- `metrics.json`, `deploys.json`, `diffs/`: what the custom tools return, from handlers that run on your machine, not in the cloud

There is also a decoy: auth errors at 14:15 that fix themselves.

</details>

## Sharing one API key

A workshop room usually shares one key, so everything this app creates is kept apart by name:

- The first run gives you a handle such as `ada-4f2c`, saved in `.sre-state.json`. Set `SRE_HANDLE` in `.env` to choose your own.
- Every agent, environment, skill and memory store has your handle in its name. Where the API accepts metadata, it is tagged with your handle too.
- Resource IDs are saved in `.sre-state.json` and reused, so restarting the app creates nothing new.
- `python cleanup.py` removes only the resources in your own state file. Try `--dry-run` first.

A shared key is still a shared key. Anyone holding it can read or delete anything it can reach. Organisers: create the key in a workspace used only for the workshop, set a spend limit, and delete the key afterwards.

Every agent runs on `claude-opus-5-5` by default. Each agent has its own model setting, so you can change the commander and the investigators separately in `.env` with `SRE_COMMANDER_MODEL` and `SRE_INVESTIGATOR_MODEL`. `claude-haiku-5-5` investigators are faster and cheaper, which helps when a room shares one key's rate limit.
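
The override can be read as a per-role lookup with a fallback. A minimal sketch, assuming `.env` has already been loaded into the process environment; the `model_for` helper is hypothetical.

```python
import os
from collections.abc import Mapping

DEFAULT_MODEL = "claude-opus-5-5"


def model_for(role: str, env: Mapping[str, str] = os.environ) -> str:
    """Hypothetical helper: the role's override if set, otherwise the default."""
    return env.get(f"SRE_{role.upper()}_MODEL") or DEFAULT_MODEL


# Override only the investigators; the commander keeps the default.
example_env = {"SRE_INVESTIGATOR_MODEL": "claude-haiku-5-5"}
print(model_for("commander", example_env))     # claude-opus-5-5
print(model_for("investigator", example_env))  # claude-haiku-5-5
```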

## What this teaches

- **Agents, environments, sessions, events**: the four core Managed Agents resources
- **Skills**: a folder of instructions the agent loads on demand, published as versions
- **Custom tools**: the agent in the cloud calls functions on your laptop over the event stream
- **Multiagent**: a coordinator with a roster of agents, each running as a thread
- **Memory stores**: persistent folders mounted into the session, read-only or read-write
- **Sandbox and session outputs**: the agent writes and runs code in its container, and the files it produces are downloaded through the Files API

## Repo layout

```
agent.py            the stubs Claude Code fills in
check.py            headless check of each part against the live API
cleanup.py          removes your cloud resources
CLAUDE.md           instructions Claude Code reads
AGENTS.md           the same instructions, for other coding agents

prompts/            what the commander and investigators are told
skills/             incident-triage-runbook, postmortem-report
memory-seed/        what the team already knows

provided.py         prompts, tool schemas, chat UI
state.py            your handle and saved resource IDs
solutions/agent.py  reference implementation
app.py, pages/      the dashboard
data/               log, metrics, deploys and diff fixtures
ui.py, assets/      styling
```

Tested with `anthropic==0.116.0` and `streamlit==1.46.1`, which `requirements.txt` pins.

## License

Apache 2.0. See [`LICENSE`](../LICENSE).
